# Confluence Cloud REST API — Endpoint Reference

All requests go to `${CONFLUENCE_BASE}` (your site's `/wiki` root, e.g.
`https://your-domain.atlassian.net/wiki`) with:

```
Authorization: Basic <base64(email:api_token)>      # curl -u handles this
Accept: application/json
Content-Type: application/json                      # on JSON bodies (attachment uploads use multipart)
```

The v2 API is under `/api/v2/`; v1 (legacy + CQL search) is under `/rest/api/`. Official docs:
`https://developer.atlassian.com/cloud/confluence/rest/v2/` and
`https://developer.atlassian.com/cloud/confluence/rest/v1/`.
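
A minimal sketch of how the base URL and headers above fit together, using only the Python standard
library. `build_request` and its parameters are hypothetical, and the email and token are
placeholders. It builds the request without sending it.

```python
import base64
import json
import urllib.parse
import urllib.request


def build_request(base, email, token, method, path, params=None, body=None):
    """Hypothetical helper: build (but do not send) an authenticated request."""
    url = base.rstrip("/") + path  # base must already end in /wiki
    if params:
        url += "?" + urllib.parse.urlencode(params)
    credentials = base64.b64encode(f"{email}:{token}".encode()).decode()
    headers = {"Authorization": f"Basic {credentials}", "Accept": "application/json"}
    data = None
    if body is not None:
        # Content-Type is only set when there is a JSON body to describe.
        data = json.dumps(body).encode()
        headers["Content-Type"] = "application/json"
    return urllib.request.Request(url, data=data, headers=headers, method=method)


# Placeholder credentials.
req = build_request("https://your-domain.atlassian.net/wiki", "me@example.com", "API_TOKEN",
                    "GET", "/api/v2/pages", params={"limit": 25})
print(req.full_url)  # https://your-domain.atlassian.net/wiki/api/v2/pages?limit=25
```

Send it with `urllib.request.urlopen(req)` and parse the response with `json.load`.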

## Table of contents

- [Pages](#pages)
- [Body formats](#body-formats)
- [Spaces](#spaces)
- [Blog posts](#blog-posts)
- [Comments](#comments)
- [Attachments](#attachments)
- [Labels](#labels)
- [Versions](#versions)
- [Content properties](#content-properties)
- [Whiteboards, databases, custom content](#whiteboards-databases-custom-content)
- [Search (CQL — v1)](#search-cql--v1)
- [CQL reference](#cql-reference)
- [Content conversion (v1)](#content-conversion-v1)
- [Storage format macros](#storage-format-macros)
- [Users & groups](#users--groups)
- [Space permissions & settings](#space-permissions--settings)
- [Cross-cutting notes](#cross-cutting-notes)

---

## Pages

- **`GET /api/v2/pages`** — List all pages. Params: `id` (comma-sep), `space-id`, `status` (`current`/`archived`/`deleted`/`trashed`), `title`, `body-format`, `sort` (`id`/`created-date`/`modified-date`/`title`, prefix `-` for desc), `cursor`, `limit` (max 250).
- **`GET /api/v2/pages/{id}`** — One page. Params: `body-format`, `get-draft` (bool), `version` (number — fetch a historical version), `include-labels`, `include-properties`, `include-operations`, `include-likes`, `include-versions`, `include-version`, `include-favorited-by-current-user-status`.
- **`POST /api/v2/pages`** — Create. Body: `{"spaceId","status":"current"|"draft","title","parentId","body":{"representation","value"}}`. `spaceId` and `parentId` are numeric strings. Title unique per space.
- **`PUT /api/v2/pages/{id}`** — Update. Body: `{"id","status","title","spaceId","parentId","body":{...},"version":{"number":<version you read + 1>,"message"}}`. Increment version or get `409`.
- **`DELETE /api/v2/pages/{id}`** — Move to trash (soft delete). Params: `purge` (bool — permanent, requires admin), `draft` (bool — delete a draft).
- **`GET /api/v2/pages/{id}/children`** — **Deprecated**, use `/direct-children`. Child pages only. Params: `cursor`, `limit`, `sort`.
- **`GET /api/v2/pages/{id}/descendants`** — Descendants down to `depth` levels, so the default does not return a deep tree in full. Params: `depth` (1–10, default 2), `limit`, `cursor`.
- **`GET /api/v2/pages/{id}/ancestors`** — Ancestor chain from root to parent (excludes the page itself).
- **`GET /api/v2/pages/{id}/direct-children`** — Direct children of any type — pages, whiteboards, databases, folders, etc. Params: `cursor`, `limit`, `sort`.
- **`GET /api/v2/pages/{id}/operations`** — Permitted operations for the current user (`read`, `update`, `delete`, `create`, …).
- **`GET /api/v2/pages/{id}/likes/count`** — Like count.
- **`GET /api/v2/pages/{id}/likes/users`** — Who liked it.
- **`GET /api/v2/spaces/{spaceId}/pages`** — Pages in a space. Params: `depth` (`all`/`root`), `sort`, `status`, `title`, `body-format`, `limit`, `cursor`.
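
A sketch of the create and update bodies described above. Both function names are hypothetical, and
`update_payload` assumes `page` is a `GET /api/v2/pages/{id}` response carrying `id`, `title`,
`spaceId`, and `version.number`.

```python
def create_payload(space_id, title, storage_value, parent_id=None):
    """Hypothetical helper: body for POST /api/v2/pages."""
    payload = {
        "spaceId": str(space_id),  # numeric string, not a JSON number
        "status": "current",
        "title": title,
        "body": {"representation": "storage", "value": storage_value},
    }
    if parent_id is not None:
        payload["parentId"] = str(parent_id)
    return payload


def update_payload(page, storage_value, message=""):
    """Hypothetical helper: body for PUT /api/v2/pages/{id}, built from the page just read."""
    payload = create_payload(page["spaceId"], page["title"], storage_value, page.get("parentId"))
    payload["id"] = str(page["id"])
    # Assumption: the GET response exposes the current version as version.number.
    payload["version"] = {"number": page["version"]["number"] + 1, "message": message}
    return payload


# Illustrative stand-in for a GET response.
page = {"id": "12345", "title": "Runbook", "spaceId": "678", "version": {"number": 4}}
print(update_payload(page, "<p>Updated.</p>")["version"]["number"])  # 5
```

Deriving the update from the page you just read keeps the title and version number in step with the
server.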

## Body formats

Request with `?body-format=X` on GETs; set `body.representation` on writes.

- **`storage`** (R+W) — String of XHTML with `<ac:...>` macros (see [Storage format macros](#storage-format-macros)).
- **`atlas_doc_format`** (R+W) — **A JSON string** containing an ADF document — parse it again: `jq '.body.atlas_doc_format.value | fromjson'`. On write, the value must be a JSON-encoded string, not a nested object.
- **`view`** (R) — Rendered HTML, macros expanded. Relative URLs. Best for reading.
- **`export_view`** (R) — Like `view` but absolute URLs.
- **`anonymous_export_view`** (R) — Export view as seen by an anonymous user.
- **`styled_view`** (R) — View with inline styles.
- **`editor`** (R) — Internal editor format. Avoid.
- **`wiki`** (W) — Legacy wiki markup. Deprecated.

ADF (`atlas_doc_format`) uses the same node types as Jira descriptions — `doc`, `paragraph`,
`heading`, `bulletList`, `codeBlock`, `table`, `panel`, etc. — so content can round-trip between the
two products.
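
The double encoding is easy to get wrong, so here is a minimal sketch of both directions. The helper
names are hypothetical and the sample document is illustrative.

```python
import json


def adf_body(doc):
    """Hypothetical helper: wrap an ADF document for a write."""
    # value must be a JSON-encoded string, not the dict itself.
    return {"representation": "atlas_doc_format", "value": json.dumps(doc)}


def read_adf(page):
    """Hypothetical helper: decode the ADF string from an already-parsed GET response."""
    return json.loads(page["body"]["atlas_doc_format"]["value"])


# Illustrative one-paragraph document.
doc = {
    "type": "doc",
    "version": 1,
    "content": [{"type": "paragraph", "content": [{"type": "text", "text": "Hello"}]}],
}
body = adf_body(doc)
print(type(body["value"]).__name__)  # str
```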

## Spaces

- **`GET /api/v2/spaces`** — List. Params: `ids`, `keys` (comma-sep), `type` (`global`/`personal`), `status` (`current`/`archived`), `labels`, `favorited-by`, `not-favorited-by`, `sort`, `description-format`, `include-icon`, `cursor`, `limit`.
- **`GET /api/v2/spaces/{id}`** — One space. Params: `description-format`, `include-icon`, `include-operations`, `include-properties`, `include-permissions`, `include-role-assignments`, `include-labels`.
- **`POST /api/v2/spaces`** — Create. Body: `{"name","key","alias","description":{"representation":"plain"|"view","value"},"roleAssignments":[...]}`.
- **`GET /api/v2/spaces/{id}/pages`** — Pages in a space.
- **`GET /api/v2/spaces/{id}/blogposts`** — Blog posts in a space.
- **`GET /api/v2/spaces/{id}/labels`** — Space labels.
- **`GET /api/v2/spaces/{id}/content/labels`** — Labels used on content in the space.
- **`GET/POST /api/v2/spaces/{id}/properties`** — Space properties (arbitrary JSON).
- **`GET /api/v2/spaces/{id}/operations`** — Permitted operations.
- **`GET /api/v2/spaces/{id}/permissions`** — Space permission grants.
- **`GET /api/v2/space-roles`** — Available space roles.

Space IDs are numeric in v2 (not the string key). Look the ID up from the key via `?keys=ENG`.
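
A sketch of that lookup. `get_json(path, params)` is a hypothetical callable that performs an
authenticated GET and returns parsed JSON; the sketch assumes matches arrive in a `results` array
whose items have `id` and `key`.

```python
def space_id_for_key(get_json, key):
    """Hypothetical helper: resolve a space key such as ENG to its numeric v2 ID."""
    data = get_json("/api/v2/spaces", {"keys": key})
    # Assumption: list responses look like {"results": [{"id": ..., "key": ...}]}.
    for space in data.get("results", []):
        if space["key"] == key:
            return str(space["id"])  # request bodies expect a string
    raise LookupError(f"no visible space with key {key!r}")
```

An empty result can mean either that the key does not exist or that the caller cannot see the space.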

## Blog posts

Same shape as pages — swap the resource name.

- **`GET /api/v2/blogposts`** — List. Same params as for pages.
- **`GET /api/v2/blogposts/{id}`** — One post.
- **`POST /api/v2/blogposts`** — Create. Body: `{"spaceId","status","title","body":{...}}`. No `parentId`.
- **`PUT/DELETE /api/v2/blogposts/{id}`** — Update / delete. Same version rules as pages.
- **`GET /api/v2/blogposts/{id}/footer-comments`** — Comments.
- **`GET /api/v2/blogposts/{id}/attachments`** — Attachments.
- **`GET /api/v2/blogposts/{id}/labels`** — Labels.
- **`GET /api/v2/blogposts/{id}/likes/count`** — Likes.

## Comments

Two types: **footer** (page-level thread at the bottom) and **inline** (anchored to highlighted text
— created from the editor; the API can read and reply but can't anchor a new selection).

- **`GET /api/v2/footer-comments`** — All footer comments you can see. Params: `body-format`, `sort`, `cursor`, `limit`.
- **`POST /api/v2/footer-comments`** — Create. Body: `{"pageId"|"blogPostId"|"parentCommentId"|"attachmentId"|"customContentId","body":{...}}`. Exactly one parent field.
- **`GET/PUT/DELETE /api/v2/footer-comments/{id}`** — One comment. PUT body: `{"version":{"number":<version you read + 1>},"body":{...}}`.
- **`GET /api/v2/footer-comments/{id}/children`** — Replies in the thread.
- **`GET /api/v2/footer-comments/{id}/operations`** — Permitted operations.
- **`GET /api/v2/footer-comments/{id}/likes/count`** — Likes.
- **`GET/POST /api/v2/inline-comments`** — Inline comments. POST body includes `inlineCommentProperties: {"textSelection","textSelectionMatchCount","textSelectionMatchIndex"}`.
- **`GET/PUT/DELETE /api/v2/inline-comments/{id}`** — One inline comment.
- **`GET /api/v2/inline-comments/{id}/children`** — Inline thread replies.
- **`GET /api/v2/pages/{id}/footer-comments`** — Footer comments on a page.
- **`GET /api/v2/pages/{id}/inline-comments`** — Inline comments on a page. Param: `resolution-status` (`open`/`resolved`/`dangling`).
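
A sketch of the footer-comment POST body, with a hypothetical helper name.

```python
PARENT_FIELDS = {"pageId", "blogPostId", "parentCommentId", "attachmentId", "customContentId"}


def footer_comment_payload(storage_value, **parent):
    """Hypothetical helper: body for POST /api/v2/footer-comments."""
    if len(parent) != 1 or not set(parent) <= PARENT_FIELDS:
        raise ValueError(f"pass exactly one of {sorted(PARENT_FIELDS)}")
    payload = {field: str(value) for field, value in parent.items()}
    payload["body"] = {"representation": "storage", "value": storage_value}
    return payload
```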

## Attachments

- **`GET /api/v2/attachments`** — All attachments you can see. Params: `sort`, `cursor`, `status`, `mediaType`, `filename`, `limit`.
- **`GET /api/v2/attachments/{id}`** — Metadata. Returns `downloadLink` / `_links.download` (relative to the `/wiki` root — prepend `${CONFLUENCE_BASE}`). Those ad-hoc `/download/attachments/...` URLs are deprecated; prefer the v1 `.../download` endpoint below.
- **`DELETE /api/v2/attachments/{id}`** — Move to trash. Param: `purge`.
- **`GET /api/v2/attachments/{id}/thumbnail/download`** — Thumbnail bytes.
- **`GET /api/v2/pages/{id}/attachments`** — Attachments on a page.
- **`GET /api/v2/blogposts/{id}/attachments`** — Attachments on a blog post.
- **`GET /api/v2/attachments/{id}/versions`** — Version history.
- **`GET /api/v2/attachments/{id}/operations`** — Permitted operations.
- **`POST /rest/api/content/{id}/child/attachment`** (v1) — **Upload.** `Content-Type: multipart/form-data`, field `file`, optional `comment` and `minorEdit`. Header `X-Atlassian-Token: nocheck` required. Same filename → new version.
- **`GET /rest/api/content/{id}/child/attachment/{attId}/download`** (v1) — **Download** raw bytes. 302 redirect — use `-L`.
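
A minimal sketch of the upload request, encoding the multipart body by hand. `upload_request` and its
parameters are hypothetical; `auth_header` is assumed to be a ready-made `Basic ...` value. It builds
the request without sending it.

```python
import mimetypes
import urllib.request
import uuid


def upload_request(base, auth_header, content_id, filename, data, comment=None):
    """Hypothetical helper: build the v1 multipart upload request."""
    if any(ch in filename for ch in '"\r\n'):
        raise ValueError("filename would break the multipart header")
    boundary = uuid.uuid4().hex
    mime = mimetypes.guess_type(filename)[0] or "application/octet-stream"
    head = (f"--{boundary}\r\n"
            f'Content-Disposition: form-data; name="file"; filename="{filename}"\r\n'
            f"Content-Type: {mime}\r\n\r\n")
    body = head.encode() + data + b"\r\n"
    if comment is not None:
        body += (f"--{boundary}\r\n"
                 'Content-Disposition: form-data; name="comment"\r\n\r\n'
                 f"{comment}\r\n").encode()
    body += f"--{boundary}--\r\n".encode()  # closing boundary
    headers = {
        "Authorization": auth_header,
        "Accept": "application/json",
        "X-Atlassian-Token": "nocheck",  # required on uploads
        "Content-Type": f"multipart/form-data; boundary={boundary}",
    }
    url = f"{base}/rest/api/content/{content_id}/child/attachment"
    return urllib.request.Request(url, data=body, headers=headers, method="POST")
```

With curl, `-F "file=@-;filename=diagram.png;type=image/png"` with the file sent on stdin
(`< ./diagram.png`) produces the multipart body and boundary for you; you still need
`-H 'X-Atlassian-Token: nocheck'`.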

## Labels

- **`GET /api/v2/labels`** — All labels. Params: `prefix` (`global`/`my`/`team`), `label-id`, `sort`, `cursor`, `limit`.
- **`GET /api/v2/labels/{id}/pages`** — Pages carrying a label (by numeric label ID). Params: `space-id`, `body-format`, `sort`, `cursor`, `limit`.
- **`GET /api/v2/labels/{id}/blogposts`** — Blog posts carrying a label.
- **`GET /api/v2/labels/{id}/attachments`** — Attachments carrying a label.
- **`GET /api/v2/pages/{id}/labels`** — Labels on a page.
- **`GET /api/v2/blogposts/{id}/labels`** — Labels on a blog post.
- **`GET /api/v2/spaces/{id}/labels`** — Labels on a space.
- **`GET /api/v2/attachments/{id}/labels`** — Labels on an attachment.
- **`POST /rest/api/content/{id}/label`** (v1) — **Add labels.** Body: `[{"prefix":"global","name":"howto"}]`. No v2 write yet.
- **`DELETE /rest/api/content/{id}/label`** (v1) — Remove. Param: `name`.
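
A small sketch of the two v1 label writes. The helpers are hypothetical and return
`(method, path, body)` tuples for whatever HTTP client you use.

```python
import json
import urllib.parse


def add_labels_call(content_id, names, prefix="global"):
    """Hypothetical helper: add labels. The body is a JSON array, even for one label."""
    body = [{"prefix": prefix, "name": name} for name in names]
    return "POST", f"/rest/api/content/{content_id}/label", json.dumps(body)


def remove_label_call(content_id, name):
    """Hypothetical helper: remove one label. The name goes in the query string."""
    query = urllib.parse.urlencode({"name": name})
    return "DELETE", f"/rest/api/content/{content_id}/label?{query}", None


print(remove_label_call(12345, "howto")[1])  # /rest/api/content/12345/label?name=howto
```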

## Versions

- **`GET /api/v2/pages/{id}/versions`** — Version history. Params: `body-format`, `cursor`, `limit`, `sort` (`-modified-date` for newest first).
- **`GET /api/v2/pages/{id}/versions/{versionNumber}`** — One historical version, including body.
- **`GET /api/v2/blogposts/{id}/versions`** — Blog post versions.
- **`GET /api/v2/footer-comments/{id}/versions`** — Comment versions.
- **`GET /api/v2/attachments/{id}/versions`** — Attachment versions.

There is no diff endpoint — to compare versions, fetch both and diff the bodies client-side.
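
One way to do that, sketched with `difflib` and the `version` param of `GET /api/v2/pages/{id}`.
`get_json(path, params)` is a hypothetical authenticated GET, and the sketch assumes the body is at
`body.storage.value`.

```python
import difflib
import re


def diff_versions(get_json, page_id, old, new):
    """Hypothetical helper: unified diff of two versions of a page's storage body."""

    def lines(version):
        page = get_json(f"/api/v2/pages/{page_id}",
                        {"version": version, "body-format": "storage"})
        value = page["body"]["storage"]["value"]  # assumed response shape
        # Break between adjacent tags so a single-line body yields a readable diff.
        return re.sub(r">\s*<", ">\n<", value).splitlines()

    return "\n".join(difflib.unified_diff(
        lines(old), lines(new), fromfile=f"v{old}", tofile=f"v{new}", lineterm=""))
```

This is a textual diff, not an XML-aware one, so reordered attributes show up as changes.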

## Content properties

Arbitrary JSON attached to pages, blog posts, comments, attachments, spaces.

- **`GET/POST /api/v2/pages/{id}/properties`** — List / create. POST body: `{"key","value":<any JSON>}`.
- **`GET/PUT/DELETE /api/v2/pages/{id}/properties/{propId}`** — One property. PUT requires `version.number`.
- Same pattern under `/blogposts/`, `/comments/` (covers both footer and inline), `/attachments/`, `/spaces/`, `/custom-content/`, `/whiteboards/`, `/databases/`.
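
Creating and updating use different verbs and paths, so a "set this key" operation has to choose. A
sketch, with a hypothetical `set_property_call`; it assumes `existing` is the `results` array from the
list endpoint, with `id`, `key`, and `version.number` on each item.

```python
def set_property_call(page_id, key, value, existing):
    """Hypothetical helper: return (method, path, body) that creates or updates a property."""
    base = f"/api/v2/pages/{page_id}/properties"
    # Assumption: items look like {"id": ..., "key": ..., "version": {"number": ...}}.
    match = next((prop for prop in existing if prop["key"] == key), None)
    if match is None:
        return "POST", base, {"key": key, "value": value}
    body = {"key": key, "value": value,
            "version": {"number": match["version"]["number"] + 1}}
    # Updates address the property by its ID, not by its key.
    return "PUT", f"{base}/{match['id']}", body
```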

## Whiteboards, databases, custom content

- **`POST /api/v2/whiteboards`** — Create. Body: `{"spaceId","title","parentId"}`.
- **`GET/DELETE /api/v2/whiteboards/{id}`** — Fetch / delete. No body-format — whiteboard content isn't readable via REST.
- **`GET /api/v2/whiteboards/{id}/direct-children`** / `/descendants` / `/ancestors` / `/operations` — Tree / permissions.
- **`POST /api/v2/databases`** — Create a Confluence database. Body: `{"spaceId","title","parentId"}`.
- **`GET/DELETE /api/v2/databases/{id}`** — Fetch / delete.
- **`GET/POST /api/v2/custom-content`** — Custom content types (app-defined). Params: `type` (required), `space-id`. Per-page filtering: `GET /api/v2/pages/{id}/custom-content`.
- **`GET/PUT/DELETE /api/v2/custom-content/{id}`** — One custom content item.
- **`POST /api/v2/embeds`** — Create a Smart Link (embed) in the content tree. Body: `{"spaceId","title","parentId","embedUrl"}`.
- **`POST /api/v2/folders`** — Create a folder.
- **`GET/DELETE /api/v2/folders/{id}`** — Fetch / delete.

## Search (CQL — v1)

v2 has no search endpoint. Use v1.

- **`GET /rest/api/content/search`** — Search **content** (pages, blog posts, attachments, comments). Params: `cql` (required), `cqlcontext` (JSON: `{"spaceKey","contentId","contentStatuses"}`), `expand`, `cursor`, `limit`. Paginate by following `_links.next`.
- **`GET /rest/api/search`** — Search **everything** (content + spaces + users). Params: `cql`, `limit`, `start`, `includeArchivedSpaces`, `excerpt` (`highlight`/`indexed`/`none`). Returns typed results under `.results[].content` / `.results[].space` / `.results[].user`.
- **`GET /rest/api/search/user`** — Search users. Params: `cql` (e.g. `user.fullname ~ "jane"`), `limit`, `start`.

Useful `expand` values on `/content/search`: `space`, `version`, `body.view`, `body.storage`,
`history`, `metadata.labels`, `ancestors`, `children.page`.
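
A sketch of paging through `/content/search` via `_links.next`. `get_json(path, params)` is a
hypothetical authenticated GET that prepends `${CONFLUENCE_BASE}` to `path`. In v1, `_links.next` is
relative to the `/wiki` root (`/rest/api/...`), so the sketch follows it as-is.

```python
def search_content(get_json, cql, limit=25, expand=(), max_pages=100):
    """Hypothetical helper: yield results across pages, up to max_pages requests."""
    path = "/rest/api/content/search"
    params = {"cql": cql, "limit": limit}
    if expand:
        params["expand"] = ",".join(expand)
    for _ in range(max_pages):
        data = get_json(path, params)
        yield from data.get("results", [])
        next_link = data.get("_links", {}).get("next")
        if not next_link:
            return  # last page
        # v1 _links.next is /wiki-root-relative: follow it as-is.
        path, params = next_link, None
```

For example, `search_content(get_json, "ancestor = 12345", expand=["space", "version"])` iterates
lazily, so you can stop early without fetching the remaining pages.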

## CQL reference

Fields: `type` (`page`/`blogpost`/`comment`/`attachment`/`space`/`user`), `id`, `title`, `text`
(full-text), `space`, `space.key`, `space.title`, `space.type`, `label`, `creator`, `contributor`,
`mention`, `watcher`, `favourite`, `parent`, `ancestor`, `container`, `created`, `lastmodified`,
`content` (on attachments/comments — the containing content's ID), `macro` (pages using a macro).

Operators: `=`, `!=`, `~` (contains / fuzzy), `!~`, `>`, `>=`, `<`, `<=`, `IN`, `NOT IN`. Logical:
`AND`, `OR`, `NOT`, parentheses. `ORDER BY <field> [ASC|DESC]`.

Functions: `currentUser()`, `now()`, `now("-7d")`, `startOfDay()`, `startOfWeek()`,
`startOfMonth()`, `startOfYear()`, `endOfDay()` etc., `currentContent()`, `currentSpace()`,
`favouriteSpaces()`, `recentlyViewedContent(limit, offset)`, `recentlyViewedSpaces(limit)`.

Examples:
- `type = page AND space = ENG AND label = "howto"`
- `type = page AND title ~ "onboard*" ORDER BY lastmodified DESC`
- `contributor = currentUser() AND lastmodified >= now("-30d")`
- `ancestor = 12345` — all descendants of a page
- `type = attachment AND container = 12345` — attachments on a page
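
When values come from user input, quote them for CQL first and URL-encode the whole query second. A
minimal sketch with hypothetical helper names, assuming backslash escaping inside double-quoted CQL
strings.

```python
from urllib.parse import urlencode


def cql_string(value):
    """Hypothetical helper: quote a value for CQL (assumes backslash escaping)."""
    return '"' + value.replace("\\", "\\\\").replace('"', '\\"') + '"'


def pages_with_label(space, label):
    """Hypothetical helper: CQL for pages in a space that carry a label."""
    return f"type = page AND space = {cql_string(space)} AND label = {cql_string(label)}"


cql = pages_with_label("ENG", "howto")
print(cql)  # type = page AND space = "ENG" AND label = "howto"
# URL-encode only after the CQL string is complete.
path = "/rest/api/content/search?" + urlencode({"cql": cql})
```

With curl, `-G --data-urlencode "cql=..."` handles the URL-encoding step.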

## Content conversion (v1)

- **`POST /rest/api/contentbody/convert/async/{to}`** — Convert between body formats. Supported conversions: `atlas_doc_format` → `editor`/`export_view`/`storage`/`styled_view`/`view`; `storage` → `atlas_doc_format`/`editor`/`export_view`/`styled_view`/`view`; `editor` → `storage`. Body: `{"representation":"atlas_doc_format"|"storage"|"editor","value":"..."}`. Returns `{"asyncId":"..."}`. The synchronous `/contentbody/convert/{to}` was removed in April 2025 — only the async form remains.
- **`GET /rest/api/contentbody/convert/async/{id}`** — Poll the conversion. `status` ∈ `WORKING`/`QUEUED`/`RERUNNING`/`COMPLETED`/`FAILED`; the converted body is in `value` when `COMPLETED`. Bound the poll loop and stop on `FAILED` (the `error` field says why). Results are cached ~5 minutes.
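
The submit-then-poll flow can be sketched as follows. `post_json(path, body)` and `get_json(path)` are
hypothetical authenticated calls returning parsed JSON; the attempt count and delay are arbitrary
choices.

```python
import time


def convert(post_json, get_json, value, source, target, attempts=20, delay=0.5):
    """Hypothetical helper: convert a body and return the converted value."""
    prefix = "/rest/api/contentbody/convert/async"
    job = post_json(f"{prefix}/{target}", {"representation": source, "value": value})
    poll_path = f"{prefix}/{job['asyncId']}"
    for _ in range(attempts):  # bounded so a stuck job cannot hang the caller
        result = get_json(poll_path)
        if result["status"] == "COMPLETED":
            return result["value"]
        if result["status"] == "FAILED":
            raise RuntimeError(f"conversion failed: {result.get('error')}")
        time.sleep(delay)  # WORKING, QUEUED, or RERUNNING: wait and retry
    raise TimeoutError(f"conversion not finished after {attempts} polls")
```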

## Storage format macros

Confluence storage format is XHTML with `ac:` / `ri:` namespaced elements for macros and resource
links. Common patterns for writing:

```xml
<!-- Headings, text, lists are plain HTML -->
<h2>Section</h2><p>Text with <strong>bold</strong> and <em>italic</em>.</p>
<ul><li>one</li><li>two</li></ul>

<!-- Link to another Confluence page -->
<ac:link><ri:page ri:content-title="Other Page" ri:space-key="ENG"/></ac:link>

<!-- Link to an attachment -->
<ac:link><ri:attachment ri:filename="diagram.png"/></ac:link>

<!-- Inline image from an attachment -->
<ac:image ac:width="600"><ri:attachment ri:filename="diagram.png"/></ac:image>

<!-- Info / warning / note panel -->
<ac:structured-macro ac:name="info"><ac:rich-text-body><p>Heads up.</p></ac:rich-text-body></ac:structured-macro>

<!-- Code block -->
<ac:structured-macro ac:name="code">
  <ac:parameter ac:name="language">python</ac:parameter>
  <ac:plain-text-body><![CDATA[print("hi")]]></ac:plain-text-body>
</ac:structured-macro>

<!-- Table of contents -->
<ac:structured-macro ac:name="toc"/>

<!-- Expand / collapse -->
<ac:structured-macro ac:name="expand">
  <ac:parameter ac:name="title">Details</ac:parameter>
  <ac:rich-text-body><p>Hidden content.</p></ac:rich-text-body>
</ac:structured-macro>

<!-- Mention a user -->
<ac:link><ri:user ri:account-id="ACCOUNT_ID"/></ac:link>

<!-- Task list -->
<ac:task-list><ac:task><ac:task-status>incomplete</ac:task-status><ac:task-body>Do the thing</ac:task-body></ac:task></ac:task-list>
```
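
Because storage format is XHTML, generated text has to be escaped, and a literal `]]>` inside a code
block would end the CDATA section early. A sketch with hypothetical helper names; it rejects source
that contains the terminator.

```python
from html import escape


def info_panel(text):
    """Hypothetical helper: info macro with escaped text."""
    return ('<ac:structured-macro ac:name="info"><ac:rich-text-body>'
            f"<p>{escape(text)}</p>"
            "</ac:rich-text-body></ac:structured-macro>")


def code_macro(language, source):
    """Hypothetical helper: code macro that rejects a CDATA terminator in the source."""
    if "]]>" in source:
        raise ValueError("source would end the CDATA section early")
    return ('<ac:structured-macro ac:name="code">'
            f'<ac:parameter ac:name="language">{escape(language)}</ac:parameter>'
            f"<ac:plain-text-body><![CDATA[{source}]]></ac:plain-text-body>"
            "</ac:structured-macro>")


value = info_panel("a < b & c") + code_macro("python", 'print("hi")')
```

Send the concatenated string as `body.value` with `body.representation` set to `storage`.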

## Users & groups

- **`GET /rest/api/user/current`** (v1) — The authenticated user. Sanity check.
- **`GET /rest/api/user`** (v1) — One user. Param: `accountId`.
- **`GET /rest/api/user/bulk`** (v1) — Multiple users. Param: `accountId` (comma-sep).
- **`GET /rest/api/user/memberof`** (v1) — Groups a user belongs to. Param: `accountId`.
- **`GET /rest/api/group`** (v1) — List groups.
- **`GET /rest/api/group/{groupId}/membersByGroupId`** (v1) — Group members.
- **`GET /rest/api/search/user`** (v1) — Search. Param: `cql` (e.g. `user.fullname ~ "jane"`).

v2 has no user endpoints yet — use v1.

## Space permissions & settings

- **`GET /api/v2/spaces/{id}/permissions`** — Permission grants. Each result: `{principal:{type,id},operation:{key,targetType}}`.
- **`POST /rest/api/space/{key}/permission`** (v1) — Grant. Body: `{"subject":{"type":"user"|"group","identifier"},"operation":{"key":"read"|"create"|...,"target":"space"|"page"|"blogpost"}}`. Revoke with DELETE `/rest/api/space/{key}/permission/{id}`.
- **`GET/PUT /rest/api/space/{key}/settings`** (v1) — Space settings (`routeOverrideEnabled`, etc.).
- **`GET/PUT/DELETE /rest/api/space/{key}/theme`** (v1) — Space theme.
- **`GET/PUT /rest/api/content/{id}/restriction`** (v1) — Page-level view/edit restrictions.
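
A sketch of the grant and revoke calls, which take the space **key** because they are v1. The helper
names are hypothetical, and passing an account ID as the `identifier` for a user is an assumption.

```python
def grant_call(space_key, subject_type, identifier, operation, target):
    """Hypothetical helper: (method, path, body) for a space permission grant."""
    if subject_type not in ("user", "group"):
        raise ValueError("subject_type must be 'user' or 'group'")
    body = {
        "subject": {"type": subject_type, "identifier": identifier},
        "operation": {"key": operation, "target": target},
    }
    return "POST", f"/rest/api/space/{space_key}/permission", body


def revoke_call(space_key, permission_id):
    """Hypothetical helper: (method, path, body) for revoking a grant by its ID."""
    return "DELETE", f"/rest/api/space/{space_key}/permission/{permission_id}", None


# Assumption: a user's identifier is their account ID.
call = grant_call("ENG", "user", "ACCOUNT_ID", "read", "space")
```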

---

## Cross-cutting notes

**`/wiki` prefix.** The Confluence API is under `/wiki`, not the site root. A missing `/wiki` gives
404s on every call. Jira on the same site is at the root (`/rest/api/3/...` with no `/wiki`).

**v2 uses numeric IDs.** Space, page, and comment IDs are numeric strings. v1 uses string space keys
(`ENG`), while v2 needs the numeric ID (look it up via `?keys=ENG`). v2 body fields (`spaceId`,
`parentId`) must be **strings**, not JSON numbers: `{"spaceId": 123}` is a `400`.

**`atlas_doc_format.value` is a nested JSON string.** On read, parse it:
`jq '.body.atlas_doc_format.value | fromjson'`. On write, stringify:
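`jq -n --argjson adf "$ADF_JSON" '{representation:"atlas_doc_format", value: ($adf | tojson)}'`,
where the shell variable `ADF_JSON` (any name works) holds the ADF document.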

**Titles are unique per space.** Creating a page with a title that already exists in the space
returns `400` ("A page with this title already exists").

**Version bumps are required on PUT.** Every PUT to a page, blog post, comment, or property must
carry a `version.number` one greater than the version you read. Forgetting this is the #1 source of
`409 Conflict`; you also get one if someone else saves between your read and your write.
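
A sketch of a read-modify-write loop that re-reads after a conflict. `read`, `write`, and `edit` are
hypothetical callables; `write` is assumed to raise `urllib.error.HTTPError` on an error status, as
`urlopen` does.

```python
import urllib.error


def put_with_retry(read, write, edit, attempts=3):
    """Hypothetical helper: apply edit() to the latest version, retrying on 409."""
    for attempt in range(attempts):
        current = read()          # fresh GET on every attempt
        payload = edit(current)   # rebuild the PUT body from what was just read
        payload["version"] = {"number": current["version"]["number"] + 1}
        try:
            return write(payload)
        except urllib.error.HTTPError as err:
            if err.code != 409 or attempt == attempts - 1:
                raise
```

Re-running `edit` on the fresh copy matters: bumping only the number and resending the old body would
overwrite the other person's change.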

**Deletes are soft.** DELETE moves to trash by default. `?purge=true` is permanent (admin only) and
only works on already-trashed content.
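
Permanently removing a live page therefore takes two calls. A minimal sketch, where
`delete(path, params)` is a hypothetical authenticated DELETE:

```python
def purge_page(delete, page_id, already_trashed=False):
    """Hypothetical helper: trash a page if needed, then purge it. Irreversible."""
    path = f"/api/v2/pages/{page_id}"
    if not already_trashed:
        delete(path, {})             # step 1: move to trash
    delete(path, {"purge": "true"})  # step 2: permanent, admin only
```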

**CQL lives in v1.** There is no v2 search. Mix v1 search with v2 reads freely — they return the
same numeric IDs.
